# Asana REST API — Endpoint Reference

All endpoints are rooted at `https://app.asana.com/api/1.0`. Every request carries
`Authorization: Bearer ${ASANA_TOKEN}` (the runtime injects the real value, so a placeholder is
fine) and `Accept: application/json`; write requests add `Content-Type: application/json`.

Reads return `{"data": ...}`; writes send `{"data": {...}}` and may add an `{"options": {...}}`
sibling (`opt_fields`, `opt_pretty`). Errors return `{"errors": [...]}`. Objects are keyed by string
`gid`. Compact records carry only `gid`, `name`, `resource_type` — expand with `opt_fields`.
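
A minimal sketch of these conventions using the Python standard library. `build_request` is a
hypothetical helper (not part of any Asana SDK); it assembles the URL, headers, and `data` envelope
but does not send anything.

```python
import json
import os
import urllib.parse
import urllib.request

BASE = "https://app.asana.com/api/1.0"


def build_request(method, path, params=None, data=None):
    """Hypothetical helper: build (but do not send) an Asana API request."""
    url = BASE + path
    if params:
        url += "?" + urllib.parse.urlencode(params)
    headers = {
        # Fall back to a placeholder when the variable is unset.
        "Authorization": "Bearer " + os.environ.get("ASANA_TOKEN", "placeholder"),
        "Accept": "application/json",
    }
    body = None
    if data is not None:
        # Only writes get a JSON content type and the {"data": ...} envelope.
        headers["Content-Type"] = "application/json"
        body = json.dumps({"data": data}).encode("utf-8")
    return urllib.request.Request(url, data=body, headers=headers, method=method)
```

Pass the result to `urllib.request.urlopen` to send it, e.g.
`urlopen(build_request("GET", "/users/me"))`.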

Official docs: `https://developers.asana.com/reference/rest-api-reference`.

## Table of contents

- [Users & workspaces](#users--workspaces)
- [Projects & sections](#projects--sections)
- [Tasks](#tasks)
- [Task search](#task-search)
- [Stories (comments & activity)](#stories-comments--activity)
- [Subtasks & dependencies](#subtasks--dependencies)
- [Tags](#tags)
- [Attachments](#attachments)
- [Custom fields](#custom-fields)
- [Teams & portfolios](#teams--portfolios)
- [Webhooks](#webhooks)
- [Batch API](#batch-api)
- [Audit log events](#audit-log-events)
- [Cross-cutting notes](#cross-cutting-notes)

---

## Users & workspaces

- **`GET /users/me`** — The authenticated user. Add `opt_fields=name,email,workspaces.name` to get the workspaces they belong to.
- **`GET /users`** — Users in a workspace. Params: `workspace` (required), `opt_fields`.
- **`GET /users/{user_gid}`** — One user. `user_gid` may be `me` or an email address.
- **`GET /workspaces`** — Workspaces and organizations the caller belongs to.
- **`GET /workspaces/{workspace_gid}`** — One workspace. `is_organization` distinguishes an org from a bare workspace.
- **`GET /workspaces/{workspace_gid}/users`** — Members of a workspace.

## Projects & sections

- **`GET /projects`** — List. Params: `workspace` or `team`, `archived` (bool), `opt_fields`.
- **`GET /projects/{project_gid}`** — One project: `name`, `notes`, `owner`, `members`, `current_status_update`, `due_on`, `public`, `color`.
- **`POST /projects`** — Create. Body `data`: `name`, `workspace` (or `team`), `notes`, `public`, `color`, `default_view`.
- **`PUT /projects/{project_gid}`** — Update (send only changed fields under `data`).
- **`DELETE /projects/{project_gid}`** — Delete the project.
- **`GET /projects/{project_gid}/tasks`** — Tasks in a project (offset-paginated); same rows as `GET /tasks?project=`.
- **`GET /projects/{project_gid}/sections`** — Sections, in board/list order.
- **`POST /projects/{project_gid}/sections`** — Create a section. Body `data`: `name`, optional `insert_before`/`insert_after`.
- **`GET /sections/{section_gid}`** — One section. **`PUT`** to rename, **`DELETE`** to remove.
- **`POST /sections/{section_gid}/addTask`** — Move a task into the section. Body `data`: `task`, optional `insert_before`/`insert_after`.
- **`GET /projects/{project_gid}/project_statuses`** — Status updates posted on a project.
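
Moving a task into a section known only by name takes two calls: list the sections, then post to
`addTask`. A sketch, assuming hypothetical callables `get(path)` and `post(path, body)` that return
parsed JSON, and assuming all sections come back in one response.

```python
def move_to_section(get, post, project_gid, section_name, task_gid):
    """Hypothetical helper: move a task into the section called `section_name`."""
    # Assumption: the section list fits in a single response (no paging here).
    sections = get(f"/projects/{project_gid}/sections")["data"]
    matches = [s["gid"] for s in sections if s["name"] == section_name]
    if len(matches) != 1:
        # Refuse to guess when the name is missing or ambiguous.
        raise LookupError(f"{len(matches)} sections named {section_name!r}")
    return post(f"/sections/{matches[0]}/addTask", {"data": {"task": task_gid}})
```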

## Tasks

- **`GET /tasks`** — Multiple tasks. Requires `project` OR `tag` OR `section` OR (`assignee` + `workspace`). Optional `completed_since`, `modified_since`, `opt_fields`. `scripts/asana_tasks.sh` drives this.
- **`GET /tasks/{task_gid}`** — One task; expand with `opt_fields`.
- **`POST /tasks`** — Create. Body `data` requires `workspace` OR `projects` OR `parent`, plus any of `name`, `notes`/`html_notes`, `assignee`, `due_on`/`due_at`, `start_on`, `followers`, `custom_fields`.
- **`PUT /tasks/{task_gid}`** — Update or complete (`{"data":{"completed":true}}`); replaces only sent fields.
- **`DELETE /tasks/{task_gid}`** — Delete (moves the task to the trash).
- **`POST /tasks/{task_gid}/addProject`** — Add to a project. Body `data`: `project`, optional `section`, `insert_before`/`insert_after`.
- **`POST /tasks/{task_gid}/removeProject`** — Remove from a project. Body `data`: `project`.
- **`POST /tasks/{task_gid}/addFollowers`** / **`POST /tasks/{task_gid}/removeFollowers`** — Body `data`: `followers` (user gids).
- **`POST /tasks/{task_gid}/setParent`** — Re-parent a task. Body `data`: `parent`, optional `insert_before`/`insert_after`.
- **`GET /tasks/{task_gid}/projects`** — Projects a task belongs to.
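
The `POST /tasks` requirement (at least one of `workspace`, `projects`, or `parent`) is cheap to
check before sending. A minimal sketch; `task_create_body` and the gid `"1200"` are hypothetical.

```python
import json


def task_create_body(**fields):
    """Hypothetical helper: build a POST /tasks body from keyword fields."""
    if not any(fields.get(key) for key in ("workspace", "projects", "parent")):
        raise ValueError("POST /tasks needs workspace, projects, or parent")
    return {"data": fields}


# "1200" is a made-up project gid; `projects` takes a list of gids.
body = task_create_body(name="Draft spec", projects=["1200"],
                        assignee="me", due_on="2030-01-15")
print(json.dumps(body))
```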

Key task fields (request via `opt_fields`): `name`, `notes`, `html_notes`, `completed`,
`completed_at`, `assignee`, `assignee_status`, `due_on`, `due_at`, `start_on`, `projects`,
`memberships` (project + section), `parent`, `num_subtasks`, `tags`, `custom_fields`,
`dependencies`, `dependents`, `followers`, `permalink_url`, `created_at`, `modified_at`.

## Task search

- **`GET /workspaces/{workspace_gid}/tasks/search`** — Advanced search, **premium only**. Filters: `text`, `assignee.any`/`.not`, `projects.any`/`.all`/`.not`, `sections.any`, `tags.any`, `completed`, `due_on`/`due_on.before`/`.after`, `created_at.*`, `modified_at.*`, `is_subtask`, and custom-field predicates `custom_fields.{gid}.*`. Sort: `sort_by` (`due_date`, `created_at`, `completed_at`, `modified_at`, `likes`), `sort_ascending`. There is no offset pagination: each call returns at most 100 results, and the order is not stable across repeated queries. To page manually, sort descending on `created_at` and set `created_at.before` to the last result's `created_at` on each follow-up call.
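
Manual paging on `created_at` can be sketched as a cursor loop. `get(path, params)` is a
hypothetical callable returning parsed JSON.

```python
def search_all(get, workspace_gid, filters):
    """Hypothetical helper: yield matching tasks, newest first."""
    path = f"/workspaces/{workspace_gid}/tasks/search"
    params = {
        **filters,
        "sort_by": "created_at",
        "sort_ascending": "false",
        "opt_fields": "name,created_at",  # created_at is needed for the cursor
    }
    seen = set()
    while True:
        page = get(path, params)["data"]
        # De-duplicate in case the boundary task is returned again.
        fresh = [task for task in page if task["gid"] not in seen]
        seen.update(task["gid"] for task in fresh)
        yield from fresh
        if not fresh:
            return
        # Continue from the oldest task on this page.
        params = {**params, "created_at.before": page[-1]["created_at"]}
```

If `created_at.before` is exclusive, tasks that share the boundary timestamp but fell off the page
can be skipped, so treat the result as best effort.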

## Stories (comments & activity)

- **`GET /tasks/{task_gid}/stories`** — Comments and system activity (offset-paginated). Each story has `type` (`comment`/`system`), `resource_subtype` (e.g. `comment_added`), `text`/`html_text`, `created_by`, `created_at`.
- **`POST /tasks/{task_gid}/stories`** — Add a comment. Body `data`: `text` (plain) or `html_text` (rich). Only comment stories can be created; returns `201`.
- **`GET /stories/{story_gid}`** — One story.
- **`PUT /stories/{story_gid}`** — Edit your own comment. **`DELETE /stories/{story_gid}`** — delete it.
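
Because the stories list mixes comments with system activity, reading only the discussion means
filtering on `type`. A sketch that reads a single page, assuming a hypothetical `get(path, params)`
callable that returns parsed JSON.

```python
def task_comments(get, task_gid):
    """Hypothetical helper: return (author, text) pairs for comment stories."""
    params = {"opt_fields": "type,text,created_by.name"}
    # Reads one response only; follow next_page for long histories.
    stories = get(f"/tasks/{task_gid}/stories", params)["data"]
    return [
        ((story.get("created_by") or {}).get("name"), story["text"])
        for story in stories
        if story["type"] == "comment"
    ]
```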

## Subtasks & dependencies

- **`GET /tasks/{task_gid}/subtasks`** — Subtasks of a task.
- **`POST /tasks/{task_gid}/subtasks`** — Create a subtask. Body `data`: `name` and other task fields, as in `POST /tasks`. The subtask inherits the parent's workspace.
- **`POST /tasks/{task_gid}/addDependencies`** / **`addDependents`** — Body `data`: `dependencies`/`dependents` (task gids). `removeDependencies`/`removeDependents` are the counterparts.
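
The two dependency endpoints describe the same link from opposite ends: a task waits on its
`dependencies` and is waited on by its `dependents`. A sketch with hypothetical helpers and made-up
gids, each returning a `(path, body)` pair.

```python
def waits_on(task_gid, blocker_gids):
    """Hypothetical helper: `task_gid` depends on every gid in `blocker_gids`."""
    return (f"/tasks/{task_gid}/addDependencies",
            {"data": {"dependencies": list(blocker_gids)}})


def blocks(task_gid, blocked_gids):
    """Hypothetical helper: every gid in `blocked_gids` depends on `task_gid`."""
    return (f"/tasks/{task_gid}/addDependents",
            {"data": {"dependents": list(blocked_gids)}})


# Two ways to express "task 200 waits on task 100" (made-up gids).
print(waits_on("200", ["100"]))
print(blocks("100", ["200"]))
```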

## Tags

- **`GET /workspaces/{workspace_gid}/tags`** — Tags in a workspace.
- **`POST /tags`** — Create. Body `data`: `name`, `workspace`.
- **`GET /tasks/{task_gid}/tags`** — A task's tags.
- **`POST /tasks/{task_gid}/addTag`** / **`POST /tasks/{task_gid}/removeTag`** — Body `data`: `tag` (gid).
- **`GET /tags/{tag_gid}/tasks`** — Tasks carrying a tag.

## Attachments

- **`GET /tasks/{task_gid}/attachments`** — Attachments on a task (`name`, `download_url`, `view_url`, `host`).
- **`GET /attachments/{attachment_gid}`** — One attachment's metadata.
- **`POST /attachments`** — Upload. Use `multipart/form-data`, **not** JSON, so call `curl` directly (the `asana` helper sets a JSON content type): `-F "parent=TASK_GID" -F "file=@-;filename=report.pdf;type=application/pdf" < /path/to/file`. Send the file on stdin with a plain name you typed and its `type` (`application/octet-stream` if unsure), never as `file=@NAME` or with the original name in `filename=`: curl reads `,`, `;` and `"` in a name as more files and options. For a file someone else named, get the path into `$f` (`find DIR -type f`, which skips symlinks) and use `< "$f"`. To attach an external link instead, send `--form-string` fields `resource_subtype=external`, `parent`, `url`, `name`.
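
The same upload rules can be applied when driving `curl` from a script. A sketch with hypothetical
helpers: the file goes on stdin, and the allow-list patterns (an assumption, stricter than needed)
keep `,`, `;` and `"` out of the form fields.

```python
import os
import re
import subprocess

# Assumed allow-lists for values interpolated into -F fields.
SAFE_NAME = re.compile(r"[A-Za-z0-9._-]+")
SAFE_TYPE = re.compile(r"[A-Za-z0-9.+-]+/[A-Za-z0-9.+-]+")


def upload_argv(task_gid, filename, mime="application/octet-stream"):
    """Hypothetical helper: curl arguments for POST /attachments."""
    if not (SAFE_NAME.fullmatch(task_gid) and SAFE_NAME.fullmatch(filename)
            and SAFE_TYPE.fullmatch(mime)):
        raise ValueError("use a plain gid, filename, and MIME type")
    token = os.environ.get("ASANA_TOKEN", "placeholder")
    return [
        "curl", "-sS", "https://app.asana.com/api/1.0/attachments",
        "-H", f"Authorization: Bearer {token}",
        "-H", "Accept: application/json",
        # -F makes curl send a multipart/form-data POST.
        "-F", f"parent={task_gid}",
        "-F", f"file=@-;filename={filename};type={mime}",
    ]


def upload(path, task_gid, filename, mime="application/octet-stream"):
    """Hypothetical helper: feed `path` on stdin so curl never parses its name."""
    with open(path, "rb") as source:
        result = subprocess.run(upload_argv(task_gid, filename, mime),
                                stdin=source, capture_output=True, check=True)
    return result.stdout
```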

## Custom fields

- **`GET /workspaces/{workspace_gid}/custom_fields`** — Custom fields defined in a workspace.
- **`GET /custom_fields/{custom_field_gid}`** — One field, including `enum_options`.
- **`POST /custom_fields/{custom_field_gid}/enum_options`** — Add an enum option.
- Set values on a task via `PUT /tasks/{gid}` with `data.custom_fields` = `{"{field_gid}": value}` — `value` is a string/number, an enum-option `gid`, or `null` to clear.
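
Setting an enum field means translating the option's label into its `gid` first. A sketch with a
hypothetical helper; `field` stands for the `data` of `GET /custom_fields/{custom_field_gid}`, and
its gids and labels are made up.

```python
def enum_update_body(field, option_name):
    """Hypothetical helper: PUT /tasks/{gid} body that sets or clears an enum field."""
    if option_name is None:
        value = None  # serialized as JSON null, which clears the field
    else:
        options = {opt["name"]: opt["gid"] for opt in field["enum_options"]}
        value = options[option_name]  # raises KeyError for an unknown label
    return {"data": {"custom_fields": {field["gid"]: value}}}


# Made-up field definition.
field = {"gid": "900", "enum_options": [{"gid": "901", "name": "High"},
                                        {"gid": "902", "name": "Low"}]}
print(enum_update_body(field, "High"))
```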

## Teams & portfolios

- **`GET /organizations/{workspace_gid}/teams`** — Teams in an organization.
- **`GET /users/{user_gid}/teams`** — A user's teams. Param: `organization` (required).
- **`GET /teams/{team_gid}`** — One team. **`GET /teams/{team_gid}/projects`** — its projects.
- **`GET /portfolios`** — Portfolios. Params: `workspace`, `owner` (both required).
- **`GET /portfolios/{portfolio_gid}/items`** — Projects/portfolios inside a portfolio.

## Webhooks

- **`POST /webhooks`** — Create. Body `data`: `resource` (gid to watch), `target` (your HTTPS URL), optional `filters`. Asana sends a handshake `POST` to `target` with an `X-Hook-Secret` header; echo that header back with `200` to confirm, and store the secret. Later deliveries carry `X-Hook-Signature` (HMAC-SHA256 of the request body, keyed with that secret).
- **`GET /webhooks`** — List. Param: `workspace` (required).
- **`GET /webhooks/{webhook_gid}`** — One webhook. **`DELETE /webhooks/{webhook_gid}`** — remove it.
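
A framework-agnostic sketch of the handshake and signature check. `handle_webhook` and the `state`
dict are hypothetical; it assumes the HMAC key is the handshake secret, the signature is
hex-encoded, and header names arrive in the casing shown.

```python
import hashlib
import hmac


def handle_webhook(headers, raw_body, state):
    """Hypothetical handler: return (status, response_headers) for one request."""
    if "X-Hook-Secret" in headers:
        if "secret" in state:
            return 403, {}  # do not let a later request overwrite the secret
        state["secret"] = headers["X-Hook-Secret"]
        return 200, {"X-Hook-Secret": state["secret"]}  # echo to confirm

    if "secret" not in state:
        return 401, {}
    # Assumption: hex HMAC-SHA256 of the raw bytes, keyed with the secret.
    expected = hmac.new(state["secret"].encode(), raw_body, hashlib.sha256).hexdigest()
    received = headers.get("X-Hook-Signature", "")
    if not hmac.compare_digest(expected.encode(), received.encode()):
        return 401, {}
    return 200, {}
```

Hash the raw request bytes rather than re-serialized JSON, since any whitespace change alters the
digest. Keep one persisted `state` per webhook.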

## Batch API

- **`POST /batch`** — Up to 10 sub-requests in one call. Body `data.actions[]`: each is `{relative_path, method, data?, options?}`, where `relative_path` is relative to `/api/1.0` (e.g. `/tasks/{task_gid}`). Returns an array of `{status_code, body, headers}` in request order. Each action counts as a separate request against the standard per-minute rate limiter and the concurrent request limiter (a 10-action batch consumes 10 requests); the whole batch returns `429` if any action would exceed limits.
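
Larger jobs have to be split into groups of 10, and each action's `status_code` checked on its own.
A sketch that completes many tasks, assuming a hypothetical `post(path, body)` callable returning
parsed JSON and lowercase `method` values.

```python
def complete_tasks(post, task_gids):
    """Hypothetical helper: complete tasks via /batch, return gids that failed."""
    failed = []
    for start in range(0, len(task_gids), 10):  # at most 10 actions per call
        chunk = task_gids[start:start + 10]
        actions = [
            # Assumption: the method name is given in lowercase.
            {"relative_path": f"/tasks/{gid}", "method": "put",
             "data": {"completed": True}}
            for gid in chunk
        ]
        results = post("/batch", {"data": {"actions": actions}})["data"]
        # Results come back in request order, so zip pairs them with their gids.
        failed.extend(gid for gid, result in zip(chunk, results)
                      if result["status_code"] >= 400)
    return failed
```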

## Audit log events

- **`GET /workspaces/{workspace_gid}/audit_log_events`** — Organization audit trail (Enterprise). Params: `start_at`, `end_at`, `event_type`, `actor_type`, `actor_gid`, `resource_gid`. Behaves as a stream: `next_page` keeps coming back even when no new events are available, so stop on an empty `data` array and reuse the `offset` to poll later.
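
A loop that waits for `next_page` to disappear may never end on this endpoint. A sketch that stops
on an empty page and hands back the cursor, assuming a hypothetical `get(path, params)` callable
returning parsed JSON.

```python
def drain_audit_log(get, workspace_gid, params, offset=None):
    """Hypothetical helper: return (events, offset_to_resume_from)."""
    path = f"/workspaces/{workspace_gid}/audit_log_events"
    events = []
    while True:
        query = dict(params)
        if offset:
            query["offset"] = offset
        response = get(path, query)
        events.extend(response["data"])
        next_page = response.get("next_page")
        if next_page:
            offset = next_page["offset"]
        # Caught up: either no events or no cursor was returned.
        if not response["data"] or not next_page:
            return events, offset
```

Persist the returned offset and pass it back on the next poll.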

---

## Cross-cutting notes

**The `data` envelope.** Reads return `{"data": ...}`; writes send `{"data": {...}}` and return the
result under `data`. Errors return `{"errors": [{"message","help","phrase"}]}` with no `data`.
Always read `.data` (or check `.errors`), never the top level.
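
A minimal sketch of that rule; `unwrap` and `AsanaError` are hypothetical names.

```python
import json


class AsanaError(Exception):
    """Hypothetical exception carrying the API's error messages."""


def unwrap(raw):
    """Return the `data` payload of a response body, or raise on `errors`."""
    payload = json.loads(raw)
    if "errors" in payload:
        messages = [err.get("message", "") for err in payload["errors"]]
        raise AsanaError("; ".join(messages))
    return payload["data"]
```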

**`gid`, not name or `id`.** Resources are referenced by their string `gid`; the legacy numeric `id`
is gone. Resolve names to gids via the list endpoints (workspaces, projects, users, tags) before
referencing them.

**`opt_fields` / `opt_pretty`.** Responses are *compact* (`gid`, `name`, `resource_type`) unless you
pass `opt_fields` — a comma-separated list using dot-notation for relations (`assignee.name`,
`memberships.section.name`) and a `(a|b)` group operator. `gid` is always present. On GET, append to
the query string; on POST/PUT, nest under an `options` object beside `data`. `opt_pretty=true`
indents the JSON (development only).
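
A sketch of the same field list in both positions. The task gid is made up, and the body form
nests `opt_fields` under `options`.

```python
import json
from urllib.parse import urlencode

fields = ["name", "assignee.name", "memberships.section.name"]

# GET: comma-separated value in the query string ("1200" is a made-up gid).
get_path = "/tasks/1200?" + urlencode({"opt_fields": ",".join(fields)}, safe=",")

# POST/PUT: `options` sits beside `data`.
put_body = json.dumps({"data": {"completed": True}, "options": {"opt_fields": ",".join(fields)}})

print(get_path)
print(put_body)
```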

**Dates.** `due_on` and `start_on` are dates (`YYYY-MM-DD`); `due_at` is an ISO 8601 timestamp.
`completed_since` and `modified_since` accept ISO 8601 or the literal `now`.

**Rich text.** `html_notes` (tasks) and `html_text` (stories) use Asana's HTML subset — a restricted
tag set wrapped in a single `<body>…</body>`. Plain `notes`/`text` are unformatted.
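
Text interpolated into `html_text` should be escaped so that `<` and `&` do not break the markup. A
sketch with a hypothetical helper, assuming `<strong>` is in the allowed tag set.

```python
from html import escape


def rich_comment_body(title, text):
    """Hypothetical helper: POST /tasks/{task_gid}/stories body with rich text."""
    # Assumption: <strong> is an allowed tag. Everything sits in one <body>.
    markup = (f"<body><strong>{escape(title, quote=False)}</strong>\n"
              f"{escape(text, quote=False)}</body>")
    return {"data": {"html_text": markup}}


print(rich_comment_body("Status", "latency < 50 ms & stable"))
```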

**`me`.** Most user-valued params accept the literal `me` for the authenticated user
(`assignee=me`, `assignee.any=me`).

**Pagination & limits.** Collection GETs page via `limit` (1-100) plus an opaque `offset` from
`next_page` (see `SKILL.md`, Pagination). Search does not paginate. Rate limits are per
workspace + token: 150/min free, 1500/min paid, 60/min for search, plus a cost-based limiter; `429`
carries `Retry-After`.
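
Offset paging and `429` handling fit in one loop. A sketch, assuming a hypothetical
`send(path, params)` callable that returns `(status, headers, parsed_json)` and a `Retry-After`
value given in whole seconds.

```python
import time


def paginate(send, path, params=None, sleep=time.sleep):
    """Hypothetical helper: yield every record of a collection GET."""
    query = {**(params or {}), "limit": 100}
    while True:
        status, headers, body = send(path, query)
        if status == 429:
            # Assumption: Retry-After is a number of seconds. Retry the same page.
            sleep(int(headers["Retry-After"]))
            continue
        if status >= 400:
            raise RuntimeError(body.get("errors"))
        yield from body["data"]
        next_page = body.get("next_page")
        if not next_page:
            return
        # The offset is opaque: pass it back unchanged.
        query = {**query, "offset": next_page["offset"]}
```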
